# SEC Compliance Checklist for Client-Facing Content
*Reference for the Claude for Financial Advisors compliance skill. Snapshot of the rules as of July 2026 — verify against current SEC guidance (sec.gov Marketing Rule FAQ, Division of Examinations Risk Alerts) for high-stakes reviews.*

## 1. Scope Determination

- [ ] Is the sender an SEC-registered RIA, state-registered adviser, dual registrant (RIA + BD), or broker-dealer only? Firm type decides which rules govern. "The Marketing Rule's checks" means the advertisement test below plus sections 2–4; section 5 applies to every firm type:
  - **SEC-registered RIA**: Rule 206(4)-1 (the Marketing Rule, which binds advisers registered or required to be registered with the SEC) and Section 206
  - **Dual registrant**: the Marketing Rule and Section 206, plus FINRA 2210 and Reg BI (section 8)
  - **State-registered adviser**: Section 206; the state's own advertising rule governs, so the Marketing Rule's checks run as a proxy and the CCO should check the state's rule
  - **Broker-dealer only**: FINRA 2210 and Reg BI (section 8); the Marketing Rule's checks and Section 206 are not applicable
- [ ] Is the communication an **advertisement** under Rule 206(4)-1?
  - Direct or indirect communication that **offers advisory services** to prospective clients or private fund investors, or **new or additional** advisory services to current clients or private fund investors, AND goes to **more than one person**, OR
  - The same offer, made to **one or more persons**, if it includes hypothetical performance (unless provided in response to an unsolicited request for that hypothetical performance, or to a private fund investor in a one-on-one communication), OR
  - Any **compensated testimonial or endorsement** (cash or non-cash)
- [ ] Exclusions: extemporaneous live oral communications; information in regulatory filings; most one-to-one communications without hypothetical performance (a one-to-one communication with hypothetical performance is decided by the second test above)
- [ ] Even if NOT an advertisement: Section 206 antifraud duties (no untrue statements, no misleading omissions, disclose conflicts) apply to **all** of an adviser's client communications
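
The scope questions above form a small decision procedure. A minimal sketch, assuming a reviewer has already answered each factual question as yes or no; the firm-type keys, the `Communication` fields, and `is_advertisement` are hypothetical names, and the result is a triage aid rather than a legal conclusion:

```python
from dataclasses import dataclass

# Governing rules per firm type (keys are hypothetical labels).
RULES_BY_FIRM_TYPE = {
    "sec_ria": {"Marketing Rule", "Section 206"},
    "dual": {"Marketing Rule", "Section 206", "FINRA 2210", "Reg BI"},
    "state": {"Section 206", "State advertising rule"},
    "bd_only": {"FINRA 2210", "Reg BI"},
}


@dataclass
class Communication:
    """Hypothetical record of a reviewer's answers about one communication."""
    recipients: int
    offers_advisory_services: bool  # to prospects, or new/additional services to clients
    hypothetical_performance: bool = False
    unsolicited_request: bool = False
    one_on_one_private_fund_investor: bool = False
    compensated_testimonial: bool = False
    extemporaneous_live_oral: bool = False
    regulatory_filing: bool = False


def is_advertisement(c: Communication) -> bool:
    if c.regulatory_filing:
        return False
    # Checked before the oral exclusion, so a paid oral endorsement still counts.
    if c.compensated_testimonial:
        return True
    if c.extemporaneous_live_oral or not c.offers_advisory_services:
        return False
    # First test: an offer of services to more than one person.
    if c.recipients > 1:
        return True
    # Second test: a single recipient counts only with hypothetical performance
    # and neither exception.
    excepted = c.unsolicited_request or c.one_on_one_private_fund_investor
    return c.recipients == 1 and c.hypothetical_performance and not excepted


# A one-to-one pitch that includes a backtest nobody asked for.
pitch = Communication(recipients=1, offers_advisory_services=True,
                      hypothetical_performance=True)
print(is_advertisement(pitch))  # True
```

A `False` result only skips the Marketing Rule's checks; Section 206 and the section 5 red flags still apply to an adviser's communication.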

## 2. Seven General Prohibitions — 206(4)-1(a)

Flag any content that:
1. [ ] Includes an untrue statement of a material fact, or omits a material fact necessary to make the statement not misleading
2. [ ] Includes a material statement of fact the adviser has no reasonable basis to believe it can **substantiate upon SEC demand**
3. [ ] Includes information that would reasonably be likely to cause an **untrue or misleading implication or inference** about a material fact
4. [ ] Discusses **potential benefits** without fair and balanced treatment of **material risks or limitations**
5. [ ] References **specific investment advice** in a manner that is not fair and balanced (cherry-picked winners)
6. [ ] Includes or excludes **performance results**, or presents time periods, in a manner that is not fair and balanced
7. [ ] Is **otherwise materially misleading**

## 3. Performance Advertising

- [ ] **Net performance** shown with at least equal prominence wherever gross is shown, same time period and methodology
- [ ] Performance of any portfolio or composite (other than a private fund) includes **1-, 5-, and 10-year** periods (or the portfolio's life if shorter), each with equal prominence and ending no earlier than the most recent calendar year-end
- [ ] No statement or implication that the SEC has **approved or reviewed** any performance calculation
- [ ] **Related performance**: includes all related portfolios (or meets the carve-out criteria)
- [ ] **Extracted performance**: provides (or offers to provide) results of the **total portfolio** it was extracted from
- [ ] **Hypothetical performance** (backtests, projections, targets): only with (a) policies to ensure relevance to the audience's financial situation and objectives, (b) sufficient information to understand criteria and assumptions, and (c) risks and limitations info. Generally **prohibited for mass audiences**
- [ ] **Predecessor performance**: personnel and accounts sufficiently similar; disclosures included
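
The net-of-fees and time-period items above can be checked mechanically. A minimal sketch for a portfolio other than a private fund, assuming the advertisement has been summarized as a mapping from period label to the return types shown; the labels, function names, and dates are hypothetical, and equal prominence and methodology still need a human reviewer:

```python
from datetime import date, timedelta


def required_periods(inception: date, period_end: date) -> list[str]:
    """Return 1y/5y/10y, substituting 'life' for periods the portfolio predates."""
    day_after = period_end + timedelta(days=1)
    labels = []
    for years in (1, 5, 10):
        try:
            first_day = day_after.replace(year=day_after.year - years)
        except ValueError:  # Feb 29 does not exist in the target year
            first_day = date(day_after.year - years, 3, 1)
        label = f"{years}y" if inception <= first_day else "life"
        if label not in labels:  # 'life' is listed once even if it replaces several
            labels.append(label)
    return labels


def performance_findings(inception: date, period_end: date, as_of: date,
                         shown: dict[str, set[str]]) -> list[str]:
    findings = []
    if period_end < date(as_of.year - 1, 12, 31):
        findings.append("period ends before the most recent calendar year-end")
    for label in required_periods(inception, period_end):
        if label not in shown:
            findings.append(f"{label}: period missing")
    for label, kinds in shown.items():
        if "gross" in kinds and "net" not in kinds:
            findings.append(f"{label}: gross shown without net")
    return findings


# Hypothetical portfolio launched in March 2019, too young for a 10-year figure.
shown = {"1y": {"gross", "net"}, "5y": {"gross"}}
print(performance_findings(date(2019, 3, 1), date(2025, 12, 31),
                           date(2026, 7, 15), shown))
# ['life: period missing', '5y: gross shown without net']
```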

## 4. Testimonials, Endorsements, Third-Party Ratings

- [ ] Clear and prominent disclosure: is the promoter a **client/investor or not**; is compensation (cash or non-cash) provided; material conflicts of interest
- [ ] Written agreement with compensated promoters (> de minimis $1,000/12mo); promoter not a "bad actor" (disqualification provisions)
- [ ] Third-party ratings: disclose **date and period** of the rating, **identity of the rating provider**, and whether **compensation was paid** in connection with obtaining/using it; adviser has reasonable basis that the survey methodology was fair (structured to make it equally easy to give favorable and unfavorable responses)
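
The $1,000 de minimis threshold is a running total rather than a per-payment limit, so several small payments can cross it. A minimal sketch, assuming non-cash compensation has already been converted to a dollar value and the window ends on the review date; the function names and payment amounts are hypothetical:

```python
from datetime import date
from decimal import Decimal

DE_MINIMIS = Decimal("1000")


def trailing_12_month_total(payments: list[tuple[date, Decimal]], as_of: date) -> Decimal:
    """Sum payments made after the same date a year earlier, through as_of."""
    try:
        window_start = as_of.replace(year=as_of.year - 1)
    except ValueError:  # as_of is Feb 29
        window_start = date(as_of.year - 1, 2, 28)
    return sum(
        (amount for paid_on, amount in payments if window_start < paid_on <= as_of),
        Decimal("0"),
    )


def exceeds_de_minimis(payments: list[tuple[date, Decimal]], as_of: date) -> bool:
    # Strictly greater than: exactly $1,000 is still de minimis.
    return trailing_12_month_total(payments, as_of) > DE_MINIMIS


# Hypothetical payments to one promoter; the first falls outside the window.
payments = [
    (date(2025, 6, 1), Decimal("900.00")),
    (date(2025, 9, 15), Decimal("600.00")),
    (date(2026, 3, 1), Decimal("450.00")),
]
print(trailing_12_month_total(payments, date(2026, 7, 1)))  # 1050.00
print(exceeds_de_minimis(payments, date(2026, 7, 1)))       # True
```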

## 5. Language Red Flags (any audience, any channel)

Flag these words/patterns for rework:
- "Guaranteed," "assure," "promise," "no risk," "risk-free," "can't lose," "safe" (as absolute)
- "Will" + outcome ("will outperform," "will grow") → prefer "designed to," "seeks to," "historically has"
- "Best," "top," "#1," "leading" without substantiation and source
- "Approved/vetted by the SEC" or use of "RIA" as a credential implying endorsement
- Superlatives about past picks without the fair-and-balanced context
- Fee statements that omit material fee components ("we only charge X" when other costs exist)
- Tax or legal conclusions stated as certainties ("this is tax-free" without qualifiers/scope)
- Urgency/pressure tactics ("act now before it's too late")
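
The word-level patterns above lend themselves to a first-pass scan. A minimal keyword-matching sketch, assuming plain-text input; the category names, regular expressions, and `scan` helper are hypothetical and cover only the literal examples in the list:

```python
import re

# Hypothetical patterns; \u2019 is the curly apostrophe common in pasted copy.
RED_FLAGS = {
    "absolute": r"\b(?:guarantee[ds]?|assure[ds]?|promise[ds]?|no risk|risk-free"
                r"|can['\u2019]t lose|safe)\b",
    "will + outcome": r"\bwill (?:outperform|grow)\b",
    "superlative": r"\b(?:best|top|leading)\b|#1\b",
    "SEC endorsement": r"\b(?:approved|vetted) by the SEC\b",
    "tax certainty": r"\btax-free\b",
    "urgency": r"\bact now\b|\bbefore it['\u2019]s too late\b",
}


def scan(text: str) -> list[tuple[str, str]]:
    """Return (category, matched text) pairs in the order they appear."""
    hits = [
        (match.start(), category, match.group())
        for category, pattern in RED_FLAGS.items()
        for match in re.finditer(pattern, text, re.IGNORECASE)
    ]
    return [(category, found) for _, category, found in sorted(hits)]


print(scan("Our #1 strategy will outperform. Act now!"))
# [('superlative', '#1'), ('will + outcome', 'will outperform'), ('urgency', 'Act now')]
```

Each hit is a prompt for review, not a finding: "not a guarantee of future results" matches even though it is standard disclosure language, while omitted fee components and cherry-picked past picks do not match at all.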

## 6. Required/Typical Disclosures Library

Adapt to the firm's approved language:
- **General advisory**: "Advisory services offered through [Firm], an SEC-registered investment adviser. Registration does not imply a certain level of skill or training."
- **Performance**: "Past performance is not a guarantee of future results. All investing involves risk, including possible loss of principal. Performance shown is net of fees unless otherwise stated. [Benchmark] shown for comparison; you cannot invest directly in an index."
- **Forward-looking**: "Projections and forward-looking statements are hypothetical in nature, do not reflect actual results, and are not guarantees of future results."
- **Testimonial**: "This testimonial was provided by a current client [/ non-client]. [No] compensation was provided. [Material conflicts: ...]"
- **Third-party rating**: "[Rating] awarded [date] for [period] by [provider]. [Compensation [was/was not] paid to receive or promote the rating.]"
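
Every bracketed field in these templates has to be resolved before the content goes out. A minimal sketch that fills the third-party rating template and checks a draft for leftover brackets; the function names, rating, and provider are hypothetical, and the firm's approved wording takes precedence:

```python
import re


def rating_disclosure(rating: str, awarded: str, period: str,
                      provider: str, compensation_paid: bool) -> str:
    """Fill the third-party rating template, resolving the was/was not choice."""
    verb = "was" if compensation_paid else "was not"
    return (f"{rating} awarded {awarded} for {period} by {provider}. "
            f"Compensation {verb} paid to receive or promote the rating.")


def unfilled_placeholders(text: str) -> list[str]:
    """Return bracketed spans still in the text (innermost only when nested)."""
    return re.findall(r"\[[^\[\]]*\]", text)


# Hypothetical rating and provider.
filled = rating_disclosure("Example Award", "March 2026", "calendar 2025",
                           "Example Ratings Co", compensation_paid=True)
print(unfilled_placeholders(filled))  # []
print(unfilled_placeholders("Advisory services offered through [Firm]."))  # ['[Firm]']
```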

## 7. Books and Records — Rule 204-2

- [ ] Retain a copy of every advertisement and communications relating to advice given or receipt/disbursement of funds/securities
- [ ] Retention: **5 years** from end of the fiscal year of last use/dissemination, in an easily accessible place, **the first 2 years in an appropriate office of the adviser**
- [ ] Retain substantiation backup for material claims of fact; questionnaires/surveys behind ratings; written agreements with promoters
- [ ] **Off-channel communications**: business communications via personal text/WhatsApp/personal email that aren't captured by the firm's archive are a major SEC enforcement focus (multi-billion-dollar sweep across BDs and RIAs). All business comms must occur on approved, archived channels
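
The retention clock starts at fiscal year-end, not on the date of last use, so the total holding time can approach six years. A minimal sketch of the date arithmetic, assuming both the 2-year and 5-year periods run from that same fiscal year-end and that the year-end is a fixed month and day other than February 29; `retention_dates` and the sample dates are hypothetical:

```python
from datetime import date


def retention_dates(last_used: date, fye_month: int = 12,
                    fye_day: int = 31) -> tuple[date, date]:
    """Return (keep in office until, keep accessible until)."""
    fiscal_year_end = date(last_used.year, fye_month, fye_day)
    # Use after this calendar year's fiscal close falls in the next fiscal year.
    if last_used > fiscal_year_end:
        fiscal_year_end = fiscal_year_end.replace(year=fiscal_year_end.year + 1)
    # Assumption: both periods are counted from the same fiscal year-end.
    in_office = fiscal_year_end.replace(year=fiscal_year_end.year + 2)
    accessible = fiscal_year_end.replace(year=fiscal_year_end.year + 5)
    return in_office, accessible


# Calendar fiscal year, advertisement last used in March 2026.
print(*retention_dates(date(2026, 3, 10)))        # 2028-12-31 2031-12-31
# June 30 fiscal year-end, advertisement last used in August 2026.
print(*retention_dates(date(2026, 8, 1), 6, 30))  # 2029-06-30 2032-06-30
```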

## 8. Broker-Dealer Rules (broker-dealer activity, including dual registrants)

- [ ] **Reg BI** (recommendations to retail customers in a BD capacity): Disclosure, Care, Conflict of Interest, and Compliance obligations; Form CRS delivered
- [ ] **FINRA Rule 2210**: retail communications fair and balanced, no exaggerated/unwarranted/misleading claims, principal approval and filing requirements for certain categories

## 9. Verdict Rubric

- **Fail**: violates a general prohibition or a specific rule requirement as written; must be fixed before sending
- **Flag**: a likely problem, or one that turns on context the review doesn't have, that a disclosure, qualifier, or rewording may resolve; show the fix
- **Note**: acceptable as written, but worth the reviewer seeing; a best-practice improvement is available
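
The rubric grades individual findings. A minimal sketch of how it could be encoded; the `classify` helper is hypothetical, not part of the rubric:

```python
from enum import IntEnum


class Verdict(IntEnum):
    """Ordered so that a larger value is more severe."""
    NOTE = 1
    FLAG = 2
    FAIL = 3


def classify(violates_as_written: bool, likely_problem: bool,
             needs_missing_context: bool) -> Verdict:
    """Map a reviewer's answers about one finding to a rubric level."""
    if violates_as_written:
        return Verdict.FAIL
    if likely_problem or needs_missing_context:
        return Verdict.FLAG
    return Verdict.NOTE


findings = [classify(False, False, False), classify(False, False, True)]
print([finding.name for finding in findings])  # ['NOTE', 'FLAG']
```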
